## Summary

What this PR adds or changes, in a sentence or two.

## Directory

Which directory the entry lives in (for example `claude-code/hooks/<name>/`).

## Pre-flight

Full checklist: `_template/PREFLIGHT.md`

- [ ] Public models only; nothing unreleased is used or mentioned
- [ ] No internal codenames, go-links, internal URLs, Slack links or employee-only docs
- [ ] No secrets, internal email addresses, customer data or internal metrics
- [ ] No trademarks in the entry name
- [ ] Dependencies table filled in and every license permissive or flagged
- [ ] Third-party names and assets cleared and listed under Third-party notices
- [ ] Every code file carries the copyright and SPDX header
- [ ] The entry runs from a clean checkout with placeholder config only
- [ ] Entry README follows `_template/README.md`
- [ ] The pre-flight scan passes
- [ ] No automation added that pushes to, or opens PRs against, the public repo
